Welcome to AI Fluency for builders

Lesson 1 · 15 min

In this lesson

By the end, you’ll be able to:

  • Define AI Fluency and explain how it applies to your role as a builder
  • Build a reusable brief that gives AI your values, constraints, and context
  • Decide whether, when, and where to delegate to AI in the builder process

Introduction to AI Fluency for builders

Introduction to AI Fluency for builders · 4 min

This video introduces builders (product people, designers, and makers) to the course, explains what AI Fluency means in practice, and previews the 4D Framework that anchors every lesson that follows.

Key takeaways

  • Builders own the full arc from customer problem to shipped solution.
  • AI Fluency means working with AI effectively, efficiently, ethically, and safely.
  • The 4D Framework (Delegation, Description, Discernment, Diligence) anchors every lesson in this course.
  • Delegating implementation is usually safe. Delegating judgment is usually not.
  • Most AI failures trace back to earlier lapses in description, discernment, or diligence.

Exercise

Build your builder brief

In this exercise, you’ll create a reusable context document to give AI at the start of any project. Think of it as onboarding material for your AI collaborator. You’ll refer back to it in exercises throughout the course.

Part I: Self-Reflection

Before opening any AI tool, write down your answers to these four questions:

  • What are you building right now, or planning to build? Name the product, the users, and the problem it solves.
  • What’s your role, and what are you personally responsible for shipping?
  • Where do you already use AI? Where have you avoided it, and why?
  • Complete this sentence: “If AI could handle _______, I could spend more time on _______, which is where the most important decisions get made.”

Part II: Build your brief with AI

Open Claude (or any AI assistant). Tell it you’re a builder and you want to create a reusable context document for future AI collaboration. Share your Part I answers and ask it to draft a brief you can paste into future sessions.

Make sure the brief covers these key areas: what you’re building and who it’s for, your role and what you own, your constraints (team size, stack, timelines, non-negotiables), and where you do and don’t want AI involved.

Review the draft with the AI and add anything missing. Ask for a format that’s easy to copy and reuse. The result is your builder brief for the course.
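
A plain document is all this exercise needs, but if you’d rather keep your brief next to your project files, here is one minimal sketch of how the key areas could be stored and turned into paste-ready text. It assumes Python 3.9 or later. The class name, field names, section headings, and sample answers are all hypothetical placeholders, not a format the course prescribes.

```python
from dataclasses import dataclass


@dataclass
class BuilderBrief:
    """Hypothetical structure: one field per key area of the brief."""

    product: str            # what you're building and who it's for
    role: str               # your role and what you own
    constraints: list[str]  # team size, stack, timelines, non-negotiables
    ai_involved: list[str]  # where you want AI involved
    ai_excluded: list[str]  # where you don't

    def render(self) -> str:
        """Return the brief as plain text to paste into a new AI session."""

        def bullets(items: list[str]) -> str:
            return "\n".join(f"- {item}" for item in items)

        # Section headings are an assumption; rename them to suit your style.
        sections = [
            ("What I'm building", self.product),
            ("My role", self.role),
            ("Constraints", bullets(self.constraints)),
            ("Where I want AI involved", bullets(self.ai_involved)),
            ("Where I don't", bullets(self.ai_excluded)),
        ]
        # Each heading sits above its body; a blank line separates sections.
        return "\n\n".join(f"{title}\n{body}" for title, body in sections)


# Placeholder answers for illustration; replace them with your Part I answers.
brief = BuilderBrief(
    product="A booking app that helps small clinics cut missed appointments.",
    role="Product lead; I own the roadmap and what ships.",
    constraints=["Team of three", "Launch in eight weeks"],
    ai_involved=["First-draft implementation", "Test scaffolding"],
    ai_excluded=["Deciding what to build", "Final release sign-off"],
)
print(brief.render())
```

Keeping “where I want AI involved” and “where I don’t” as separate lists makes the line between delegating implementation and delegating judgment explicit every time you start a session.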

Lesson reflection

  • When you completed the sentence “If AI could handle ___, I could spend more time on ___,” what did your answer reveal about where your energy is going versus where it should go?
  • In your builder brief, what constraints or values did you name that most AI interactions have been missing?

What's next

In the next lesson, we introduce the 4D Framework and its four interconnected competencies, which will shape every AI collaboration in this course: Delegation, Description, Discernment, and Diligence.