You've reached the final quiz for AI Fluency for Builders. Its 8 questions revisit the 4D Framework and the builder's toolkit, how to write product requirements and acceptance tests with AI, and how to evaluate what AI produces. A score of 80% or higher passes. Once you pass, your completion badge is added to your account, where you can view it and share a verifiable link.
Course quiz
Quiz, 6 min