Discernment for user experience

Lesson 7 · 15 min

In this lesson

By the end, you’ll be able to:
  • Apply hierarchy, user flows, accessibility, and feedback patterns when specifying what AI should build
  • Critique AI-generated designs using feedback specific enough to act on
  • Make intentional tradeoffs among speed, polish, and user needs

Discernment for user experience · 2 min

Summary

As AI speeds up implementation, design becomes the differentiator. This lesson covers the UX principles that matter most when working with AI, why “make it look good” produces nothing useful, and how to close the gap between a critique you’d give a colleague and a description AI can execute.

Key takeaways

  • When implementation is fast, experience is the differentiator. Design literacy is a core builder skill.
  • “Make it look good” is a wish, not a spec. Describe the experience with the same precision you would use to specify a function.
  • AI does not get accessibility right by default. Specify it, then audit what you get back.
  • A good critique and an actionable AI description are different artifacts. Learn to translate between them.
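
One way to see the difference between a wish and a spec is to write the experience as a function from screen state to what the user sees. Here is a minimal sketch for a single wait time screen. The three states, every type, field, and function name, the wording, and the 15-minute staleness cutoff are assumptions for illustration, not part of the project brief.

```typescript
// Hypothetical states for one wait time screen (assumed, not from the brief).
type WaitView =
  | { kind: "loading" }
  | { kind: "ready"; clinic: string; waitMinutes: number; updatedMinutesAgo: number }
  | { kind: "error" };

// Hypothetical description of what the user experiences in a given state.
interface ScreenSpec {
  primary: string; // hierarchy: shown first and most prominently
  secondary: string; // supporting context, shown below the primary text
  action: string | null; // next step offered to the user, if any
  announce: "polite" | "assertive"; // aria-live value for screen readers
}

// Assumption: data older than this should be flagged as possibly out of date.
const STALE_AFTER_MINUTES = 15;

function specFor(view: WaitView): ScreenSpec {
  switch (view.kind) {
    case "loading":
      // Feedback: acknowledge the request instead of showing a blank screen.
      return {
        primary: "Checking wait times",
        secondary: "This usually takes a moment.",
        action: null,
        announce: "polite",
      };
    case "ready": {
      const stale = view.updatedMinutesAgo > STALE_AFTER_MINUTES;
      // Hierarchy: the wait time leads; clinic name and freshness follow.
      return {
        primary: `${view.waitMinutes} min wait`,
        secondary: `${view.clinic}, updated ${view.updatedMinutesAgo} min ago`,
        action: stale ? "Refresh" : null,
        announce: "polite",
      };
    }
    case "error":
      // Error handling: say what went wrong and what to do next.
      return {
        primary: "We couldn't load wait times",
        secondary: "Check your connection, then try again.",
        action: "Try again",
        announce: "assertive",
      };
  }
}
```

A spec in this shape also helps with translation. The critique “the wait time gets lost” might become “render the primary text first and larger than anything else on the screen,” which AI can act on and you can check.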

Exercise

The Clinic Wait Time Project, Part 3

Write a design spec for your clinic app (user flows, information hierarchy, interaction patterns), then rebuild the app with AI against that spec. Critique the result: where did AI nail it, and where is it technically correct but experientially flat? Run a quick accessibility audit and document what AI missed. Use these four criteria to guide your critique:

  • Clarity & Mental Model: Does the output use language and patterns a clinic admin would recognize?
  • Information Hierarchy: Is the most important information the first thing users see?
  • Accessibility: Does it pass color contrast, screen reader, and keyboard navigation checks?
  • Feedback & Error Handling: Does the interface acknowledge user actions and explain what to do when something goes wrong?
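
Of the accessibility checks, color contrast is the one you can reduce to arithmetic. Here is a minimal sketch, assuming you audit against the WCAG 2 level AA thresholds (4.5:1 for normal text, 3:1 for large text) and that your colors are opaque six-digit hex values. The function names and sample colors are hypothetical.

```typescript
// Hypothetical helpers; assumes opaque colors written as "#rrggbb".

// Convert one 8-bit sRGB channel (0-255) to its linear-light value (0-1).
function linearize(channel: number): number {
  const c = channel / 255;
  return c <= 0.04045 ? c / 12.92 : Math.pow((c + 0.055) / 1.055, 2.4);
}

// WCAG relative luminance: 0 for black, 1 for white.
function luminance(hex: string): number {
  if (!/^#[0-9a-fA-F]{6}$/.test(hex)) {
    throw new Error(`Expected #rrggbb, got ${hex}`);
  }
  const r = linearize(parseInt(hex.slice(1, 3), 16));
  const g = linearize(parseInt(hex.slice(3, 5), 16));
  const b = linearize(parseInt(hex.slice(5, 7), 16));
  return 0.2126 * r + 0.7152 * g + 0.0722 * b;
}

// Contrast ratio from 1 (identical luminance) to 21 (black on white).
function contrastRatio(foreground: string, background: string): number {
  const a = luminance(foreground);
  const b = luminance(background);
  return (Math.max(a, b) + 0.05) / (Math.min(a, b) + 0.05);
}

// Assumption: level AA is the bar; large text gets the lower threshold.
function passesAA(foreground: string, background: string, largeText: boolean): boolean {
  return contrastRatio(foreground, background) >= (largeText ? 3 : 4.5);
}

// Two sample grays that look nearly identical on a white background.
const darkerGrayPasses = passesAA("#767676", "#ffffff", false); // true (about 4.54:1)
const lighterGrayPasses = passesAA("#777777", "#ffffff", false); // false (about 4.48:1)
```

The two grays differ by one step per channel, yet only one passes, so measure contrast instead of judging it by eye. This covers contrast only; screen reader and keyboard navigation still need hands-on testing.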

Lesson reflection

  • How much of your design spec describes what the interface does versus how it should feel to use?
  • What did the accessibility audit reveal: did you build with accessibility in mind from the start, or add it at the end?

What's next

You’ve looked at your Clinic Wait Time Checker through both a code lens and a UX lens. In the next lesson, you’ll tackle the hardest question: what does it mean to actually stand behind what you build?