In this lesson

By the end, you’ll be able to:

  • Define the four 4D competencies and explain how each shapes your AI collaborations
  • Tell the inner loop from the outer loop and know when to apply each
  • Map your current work to the 4Ds and find your biggest opportunity to improve

The 4D Framework for AI Fluency

The 4D Framework for AI Fluency · 7 min

Summary

This video introduces the 4D Framework (Delegation, Description, Discernment, and Diligence) and explains how each competency applies to your daily work.

Key takeaways

  • The inner loop (Description and Discernment) guides daily AI interactions. The outer loop (Delegation and Diligence) guides bigger decisions about when and how to use AI.
  • Delegation means deciding what AI handles and what stays with you.
  • Description means communicating clearly what you need and how you want AI to approach it.
  • Discernment means evaluating what AI gives back before acting on it.
  • Diligence means owning the final result fully, regardless of AI’s role.

Exercise

Map your builder brief to the 4Ds

Pull out the builder brief you created in the previous lesson. This exercise uses it to show you which competencies you’ll need most and to get you into a real AI interaction before the next lesson.

Part I: Tag your document

Read through your builder brief and mark each goal, concern, or task with the competency it most relates to:

  • Delegation: decisions about what AI should and shouldn’t handle in your builds
  • Description: questions about how to communicate requirements and intent clearly
  • Discernment: concerns about evaluating or trusting what AI produces
  • Diligence: questions about responsibility, testing, and accountability for what you ship

Which competency shows up most? That’s where your attention is already focused, and it’s usually where you’ll see the fastest gains.

Part II: Try one

From your builder brief, pick one real task that is already waiting for you. Before opening an AI tool, write down:

  • Which competencies apply? (Most real tasks involve more than one.)
  • What does “good enough” look like for this output?

Then work through one round with AI on that task. Don’t aim for a finished product; just get a useful starting point.

Part III: Reflect

Look at what you got back. Which competency felt natural? Which caught you off guard? Note one thing you’d do differently on the next pass.

Lesson reflection

  • Were you surprised by which competency dominated the items you tagged? What does that tell you?
  • How might applying the two loops have changed one of your recent AI interactions?

What’s next

In the next lesson, we’ll look at how generative AI works, including what it can and can’t do, so you can put the 4D Framework into practice with realistic expectations.